> ⚠ **No longer maintained.** This tutorial was written for models that have been retired, and this repository will be archived on or after December 21, 2026. See [Prompting best practices](https://platform.claude.com/docs/en/build-with-claude/prompt-engineering/claude-prompting-best-practices) and [Claude Academy](https://academy.claude.com).

# Welcome to Anthropic's Prompt Engineering Interactive Tutorial

## Course introduction and goals

This course gives you a comprehensive, step-by-step understanding of how to engineer optimal prompts for Claude.

**After completing this course, you will be able to**:
- Master the basic structure of a good prompt
- Recognize common failure modes and apply the '80/20' techniques that address them
- Understand Claude's strengths and weaknesses
- Build strong prompts from scratch for common use cases

## Course structure and content

This course gives you many chances to practice writing and troubleshooting prompts yourself. It is divided into **9 chapters with accompanying exercises**, plus an appendix of more advanced methods. You should **work through the course in chapter order**.

**Each lesson has an "Example Playground" area** at the bottom, where you can experiment with the lesson's examples and see for yourself how changing a prompt changes Claude's response. There is also an [answer key](https://docs.google.com/spreadsheets/d/1jIxjzUWG-6xBVIa2ay6yDpLyeuOh_hR_ZB75a47KX_E/edit?usp=sharing).
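One way to picture that kind of experiment is as a loop: send several variants of a prompt and read the responses side by side. The following is a minimal sketch, not the course's own code. The names `compare_prompts` and `fake_complete` and both sample prompts are hypothetical, and `fake_complete` is an offline stand-in that only echoes its input instead of calling Claude.

```python
from typing import Callable


def compare_prompts(prompts: list[str], complete: Callable[[str], str]) -> dict[str, str]:
    """Hypothetical helper: map each prompt variant to the response it produces."""
    return {prompt: complete(prompt) for prompt in prompts}


def fake_complete(prompt: str) -> str:
    # Assumption: offline stand-in that echoes the prompt; it does not call a model.
    return f"[response to: {prompt}]"


# Hypothetical variants: the second differs from the first by one added instruction.
variants = [
    "Write a haiku about the ocean.",
    "Write a haiku about the ocean. Reply with the poem only.",
]

results = compare_prompts(variants, fake_complete)
for prompt, response in results.items():
    print(f"PROMPT:   {prompt}\nRESPONSE: {response}\n")
```

To see real differences, replace `fake_complete` with a function that sends the prompt to Claude and returns the response text. Changing one thing per variant makes it easier to tell which edit caused a change in the response.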

Note: This tutorial uses Claude 3 Haiku, our smallest, fastest, and cheapest model in the Claude 3 family. The family's [two other models](https://docs.anthropic.com/claude/docs/models-overview), Claude 3 Sonnet and Claude 3 Opus, are more intelligent than Haiku, and Opus is the most intelligent of the three.

*This tutorial is also available on [Google Sheets using Anthropic's Claude for Sheets extension](https://docs.google.com/spreadsheets/d/19jzLgRruG9kjUQNKtCg1ZjdD6l6weA6qRXG5zLIAhC8/edit?usp=sharing). We recommend that version because it is more user-friendly.*

When you are ready to begin, go to `01_Basic Prompt Structure`.

## Table of Contents

Each chapter consists of a lesson and a set of exercises.

### Beginner
- **Chapter 1:** Basic Prompt Structure

- **Chapter 2:** Being Clear and Direct

- **Chapter 3:** Assigning Roles

### Intermediate
- **Chapter 4:** Separating Data from Instructions

- **Chapter 5:** Formatting Output & Speaking for Claude

- **Chapter 6:** Precognition (Thinking Step by Step)

- **Chapter 7:** Using Examples

### Advanced
- **Chapter 8:** Avoiding Hallucinations

- **Chapter 9:** Building Complex Prompts (Industry Use Cases)
  - Complex Prompts from Scratch - Chatbot
  - Complex Prompts for Legal Services
  - **Exercise:** Complex Prompts for Financial Services
  - **Exercise:** Complex Prompts for Coding
  - Congratulations & Next Steps

- **Appendix:** Beyond Standard Prompting
  - Chaining Prompts
  - Tool Use
  - Search & Retrieval
